Build a minimum viable eval
Ask five engineers which Claude model handles a task best, and you'll get five opinions. An eval gives you a number instead, and a useful one can start small. This lesson builds a small eval for Meridian, a fictional engineering consultancy.
The demo in this video was recorded in August 2026. It ran on Claude Haiku 4.5, Claude Sonnet 5, and Claude Opus 5. Results will differ on newer models. Each lesson's demo is a separate eval run, so its scores and costs won't match those in other lessons.
An eval is a test that models take. It has three parts: realistic inputs, the answer you expect for each, and a way to grade what each model returns. Each model runs your prompt on every input. An input together with its expected answer makes a case, and grading every case gives you a score.
Meridian's extraction prompt pulls three fields out of each monthly project report: the project ID and the schedule status, which are short values, and the top risk, which is a sentence.
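Here's a minimal sketch of the three parts working together on one field, the schedule status. The names Case, score, and fake_model are hypothetical, and both reports are made up. A real eval would call a model where fake_model stands.

```python
from dataclasses import dataclass
from typing import Callable, Optional


@dataclass
class Case:
    """One input together with the answer you expect for it."""
    report: str
    expected: Optional[str]


def score(
    cases: list[Case],
    run_model: Callable[[str], Optional[str]],
    grade: Callable[[Optional[str], Optional[str]], bool],
) -> float:
    """Run the model on every case and return the share graded correct."""
    passed = sum(grade(run_model(case.report), case.expected) for case in cases)
    return passed / len(cases)


def fake_model(report: str) -> str:
    """Hypothetical stand-in for a model call: it always gives the same answer."""
    return "delayed"


# Made-up reports, for illustration only.
cases = [
    Case("The foundation work finished six weeks late.", "delayed"),
    Case("All milestones were met this month.", "on_track"),
]

result = score(cases, fake_model, lambda answer, expected: answer == expected)
print(result)  # 0.5
```

Because the model and the grader are passed in, you can swap either one and keep the same cases.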
Building an eval is like giving an exam, with you as the teacher and the models as the students.
| The exam | The eval |
|---|---|
| The teacher writes the exam and its answer key before anyone takes it. | You write the expected answers before any model runs. |
| A scoring machine grades the multiple-choice section from the key. | Code compares a field with its expected answer. |
| The essay question goes to a teaching assistant with a grading guide. | A sentence goes to an LLM judge with a rubric. |
| The teacher grades a few essays before trusting the assistant with the rest. | You hand-grade a sample. |
An LLM judge is a second model that checks an answer and decides whether it's right. Anything that grades an answer is called a grader, whether it's code, a model, or a person. You'll build Meridian's eval in six steps:
- Choose a grader for each field
- Design the set of cases
- Write down the expected answers
- Set up the LLM judge for the top risk
- Run the models and grade their answers
- Hand-grade a sample before you trust the judge
Choose a grader for each field
There are three ways to grade an answer. The rule is to pick the quickest method that's also reliable and scalable.
- Code-based grading. Your code checks that an answer matches its expected answer exactly, or that it contains a key phrase. It's the quickest and most reliable way, and it scales to any number of cases.
- LLM judge. The judge fits answers where two different sentences can both be right. It's also quick, flexible, and scalable, but you have to test that it's reliable before you depend on it.
- Human grading. A person reads each answer, which gives the best quality but is slow and costly, so it comes last. People are still the right graders for specialized, high-stakes work and for answers that come down to judgment.
Use code for every field it can check exactly, and give the judge only what's left. Here's how that plays out for Meridian's three fields on one of its cases, report r032.
| Field | Expected answer in r032 | Grader, and why |
|---|---|---|
| project_id | MER-2524 | Code, with an exact match, because an ID is either right or wrong |
| schedule_status | delayed | Code, with an exact match, because the field can only be on_track, at_risk, or delayed |
| top_risk | Utility relocation by the gas company is running four weeks behind their committed schedule. | The judge, because there are many ways to put the same risk into words |
When a report names no risk, though, the expected top_risk answer is null, JSON's empty value. Code can check that with an exact match.
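That split between code and the judge can be sketched in a few lines, assuming each answer arrives as a dict with the three field names as keys. The function name grade_by_code and the needs_judge marker are hypothetical. The expected values come from r032, but the model's answer is made up.

```python
def grade_by_code(expected: dict, answer: dict) -> dict:
    """Grade what code can check exactly and flag the rest for the judge."""
    grades = {}

    # Short values: an exact match is enough.
    for field in ("project_id", "schedule_status"):
        matches = answer.get(field) == expected[field]
        grades[field] = "correct" if matches else "incorrect"

    if expected["top_risk"] is None:
        # JSON null loads as None. The key must be present and hold None.
        is_null = "top_risk" in answer and answer["top_risk"] is None
        grades["top_risk"] = "correct" if is_null else "incorrect"
    else:
        # Free text: "needs_judge" is a hypothetical marker for the judge's queue.
        grades["top_risk"] = "needs_judge"
    return grades


expected_r032 = {
    "project_id": "MER-2524",
    "schedule_status": "delayed",
    "top_risk": "Utility relocation by the gas company is running four weeks "
                "behind their committed schedule.",
}

# Made-up model answer that words the same risk differently.
answer = {
    "project_id": "MER-2524",
    "schedule_status": "delayed",
    "top_risk": "The gas company's utility relocation is four weeks late.",
}

grades = grade_by_code(expected_r032, answer)
print(grades)
# {'project_id': 'correct', 'schedule_status': 'correct', 'top_risk': 'needs_judge'}
```

An exact match would have failed this top_risk answer even though it names the same risk, which is why code passes it along instead of grading it.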
Design the set of cases
Four rules shape the whole set of cases. They build on the eval design principles in the docs.
- Make cases task-specific. Build them from your own real reports, because sample data only shows how a model does on samples.
- Automate the grading. You'll run the set again and again, so the everyday grading has to work without a person.
- Favor volume over polish. For the same effort, many cases graded automatically tell you more than a few graded carefully by hand.
- Stratify your edge cases. An edge case is an unusual input that production still sends, such as a scanned report. Give each kind about the share of cases it has in production, so if scanned reports are 5% of what arrives, make them about 5% of the set.
Above all, the mix of cases should look like what production sends you. Teams often take volume to mean hundreds of cases, but a set of 20 to 50 simple ones is a great start.
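In a small set, production shares rarely come out to whole numbers of cases. One way to round them, sketched here, is the largest remainder method: round every share down, then hand the leftover cases to the kinds that lost the most. The function name target_counts is hypothetical, and so is the mix, apart from the 5% example for scanned reports.

```python
def target_counts(percent_by_kind: dict[str, int], total: int) -> dict[str, int]:
    """Split `total` cases across kinds in proportion to their production share."""
    if sum(percent_by_kind.values()) != 100:
        raise ValueError("the shares must add up to 100")

    counts, remainders = {}, {}
    for kind, percent in percent_by_kind.items():
        # Integer division rounds down and keeps what was lost in rounding.
        counts[kind], remainders[kind] = divmod(percent * total, 100)

    # Give one extra case each to the kinds with the largest remainders.
    leftover = total - sum(counts.values())
    for kind in sorted(remainders, key=remainders.get, reverse=True)[:leftover]:
        counts[kind] += 1
    return counts


# Hypothetical production mix, in percent.
production_mix = {"typical": 83, "very_long": 12, "scanned": 5}

plan = target_counts(production_mix, total=30)
print(plan)  # {'typical': 25, 'very_long': 4, 'scanned': 1}
```

A rare kind can round down to zero cases in a set this small, so read the result before you use it.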
Meridian settled on 50 cases. Thirty are typical reports, 10 cover several projects, and 10 are missing-risk cases, which means reports with no risk section. Both unusual kinds reach Meridian often enough that it wants them covered.
Write down the expected answers
A set of cases whose expected answers a person has written down is called a labeled set. Write each expected answer yourself, from the report, before any model runs. The code grader compares the models' answers against them.
Meridian keeps its labeled set in one file, golden.json, with one record for each case. A record holds the case's id, its category, and the expected answer for each field. The category is typical, multi_project, or missing_risk.
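A file like that might look like the sketch here, which also catches labeling typos on load. The exact layout is an assumption: nesting the three fields under an expected key is one reasonable choice, not necessarily Meridian's. Both records and the function name load_golden are hypothetical.

```python
import json
from collections import Counter

CATEGORIES = {"typical", "multi_project", "missing_risk"}
STATUSES = {"on_track", "at_risk", "delayed"}
FIELDS = {"project_id", "schedule_status", "top_risk"}

# Made-up records in an assumed layout, standing in for the text of golden.json.
GOLDEN_JSON = """
[
  {"id": "x001", "category": "typical",
   "expected": {"project_id": "DEMO-1", "schedule_status": "at_risk",
                "top_risk": "Steel delivery may slip by two weeks."}},
  {"id": "x002", "category": "missing_risk",
   "expected": {"project_id": "DEMO-2", "schedule_status": "on_track",
                "top_risk": null}}
]
"""


def load_golden(text: str) -> list[dict]:
    """Parse the labeled set and raise ValueError on a malformed record."""
    records = json.loads(text)
    seen = set()
    for record in records:
        case_id, expected = record["id"], record["expected"]
        if case_id in seen:
            raise ValueError(f"{case_id}: duplicate id")
        seen.add(case_id)
        if record["category"] not in CATEGORIES:
            raise ValueError(f"{case_id}: unknown category")
        if set(expected) != FIELDS:
            raise ValueError(f"{case_id}: wrong set of fields")
        if expected["schedule_status"] not in STATUSES:
            raise ValueError(f"{case_id}: unknown schedule status")
        # A report with no risk section must expect null.
        if record["category"] == "missing_risk" and expected["top_risk"] is not None:
            raise ValueError(f"{case_id}: top_risk should be null")
    return records


golden = load_golden(GOLDEN_JSON)
mix = dict(Counter(record["category"] for record in golden))
print(mix)  # {'typical': 1, 'missing_risk': 1}
```

Storing the category with each record lets you check the mix of cases and, later, score each kind of report separately.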
Set up the LLM judge for the top risk
The top_risk field holds a sentence. Code can't tell whether two different sentences name the same risk, so this field goes to the judge. It's the essay question, and like the teaching assistant, the judge needs a grading guide.
That guide is a rubric, a written set of rules for what counts as correct and what counts as incorrect. It should be detailed and clear.
The judge's prompt holds the report, the answer, and the rubric. Each goes in its own XML tags, so the judge is less likely to mix them up. Your expected answer isn't in the prompt, because the judge decides from the report itself. That way an answer doesn't lose credit just for wording the risk differently from you. Keep your expected answer anyway, since it's your record of the right answer when you grade a sample by hand.
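Here's a minimal sketch of assembling that prompt. The rubric wording, the tag names, the sample report, and the function name build_judge_prompt are all assumptions for illustration, not Meridian's actual prompt.

```python
import json
from typing import Optional

# Hypothetical rubric. Write your own from the mistakes you care about.
RUBRIC = """\
Correct: the answer names the most serious risk the report states, in any wording.
Correct: the report states no risk and the answer is null.
Incorrect: the answer names a risk the report doesn't state.
Incorrect: the answer turns a routine or reassuring note into a risk.
Unknown: the report doesn't give you enough to decide."""


def build_judge_prompt(report: str, answer: Optional[str]) -> str:
    """Wrap each part in its own tags. The expected answer is never passed in."""
    # json.dumps quotes a sentence and renders None as null.
    shown_answer = json.dumps(answer, ensure_ascii=False)
    return (
        "Grade the answer against the report, using the rubric.\n\n"
        f"<report>\n{report}\n</report>\n\n"
        f"<answer>\n{shown_answer}\n</answer>\n\n"
        f"<rubric>\n{RUBRIC}\n</rubric>"
    )


# Made-up report, for illustration only.
prompt = build_judge_prompt("All milestones were met this month.", None)
print(prompt)
```

The function has no parameter for the expected answer, so it can't leak into the prompt by accident.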
The judge's decision on one answer is called its verdict. A verdict is only useful if it comes back in a shape your code can count. Structured outputs give you that. You send a JSON schema with the request, and the response has to match it. A JSON schema describes which fields the JSON may hold and what can go in each one.
Meridian's schema has two fields, explanation and verdict. The verdict must be correct, incorrect, or unknown. The explanation is a short account of why the judge decided as it did, so it's what you read when you want to know what went wrong with an answer.
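A schema with those two fields could look like this sketch. The field names and the three verdict values come from the description above. The additionalProperties setting, the parse_verdict helper, and the sample reply are assumptions. How you attach the schema to a request isn't shown, so check the structured outputs docs for that part.

```python
import json

VERDICT_SCHEMA = {
    "type": "object",
    "properties": {
        "explanation": {"type": "string"},
        "verdict": {"type": "string", "enum": ["correct", "incorrect", "unknown"]},
    },
    "required": ["explanation", "verdict"],
    # Assumption: allow no fields beyond these two.
    "additionalProperties": False,
}


def parse_verdict(reply: str) -> dict:
    """Hypothetical helper: parse a judge reply and check it has the schema's shape."""
    data = json.loads(reply)
    if not isinstance(data, dict) or set(data) != set(VERDICT_SCHEMA["required"]):
        raise ValueError("reply must hold exactly explanation and verdict")
    if not isinstance(data["explanation"], str):
        raise ValueError("explanation must be a string")
    if data["verdict"] not in VERDICT_SCHEMA["properties"]["verdict"]["enum"]:
        raise ValueError(f"unexpected verdict: {data['verdict']!r}")
    return data


# Made-up judge reply, for illustration only.
reply = '{"explanation": "The report names no risk.", "verdict": "incorrect"}'
parsed = parse_verdict(reply)
print(parsed["verdict"])  # incorrect
```

The enum is what makes verdicts countable: the judge can't answer "mostly right" or "partially correct".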
The value that matters most is unknown. It gives the judge a way out, an option to say it can't tell. Without it, the judge has to guess between the other two whenever it isn't sure.
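Your code then has to decide what to do with an unknown. One option, sketched here as an assumption rather than Meridian's method, is to leave it out of the score and list the case for a person to read. The function name summarize and the verdicts are hypothetical.

```python
from collections import Counter


def summarize(verdict_by_case: dict[str, str]) -> dict:
    """Score the decided cases and list the unknown ones for human review."""
    counts = Counter(verdict_by_case.values())
    decided = counts["correct"] + counts["incorrect"]
    return {
        # Assumption: unknown counts as neither right nor wrong.
        "score": counts["correct"] / decided if decided else None,
        "decided": decided,
        "needs_review": sorted(
            case_id
            for case_id, verdict in verdict_by_case.items()
            if verdict == "unknown"
        ),
    }


# Made-up verdicts, for illustration only.
verdicts = {
    "x001": "correct",
    "x002": "correct",
    "x003": "unknown",
    "x004": "incorrect",
    "x005": "correct",
}

summary = summarize(verdicts)
print(summary)  # {'score': 0.75, 'decided': 4, 'needs_review': ['x003']}
```

Report the number of decided cases next to the score, because a high score means little if the judge decided only a few of them.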
Run the models and grade their answers
Before anything can be graded, you need answers. Run your prompt on every case with each model you're testing, and save every answer to a file. Meridian ran its extraction prompt on all 50 cases with Claude Haiku 4.5, Claude Sonnet 5, and Claude Opus 5.
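The run itself can be two nested loops, as in this sketch. It assumes one JSON record per line as the file format. The names run_all and fake_call are hypothetical, the reports are made up, and the model names are display labels rather than API model IDs.

```python
import json
import tempfile
from pathlib import Path
from typing import Callable


def run_all(
    models: list[str],
    reports: dict[str, str],
    call_model: Callable[[str, str], dict],
    out_path: Path,
) -> None:
    """Run every model on every case and write one JSON record per line."""
    with out_path.open("w", encoding="utf-8") as out:
        for model in models:
            for case_id, report in reports.items():
                row = {
                    "model": model,
                    "case_id": case_id,
                    "answer": call_model(model, report),
                }
                out.write(json.dumps(row) + "\n")


def fake_call(model: str, report: str) -> dict:
    """Hypothetical stand-in for sending the extraction prompt to a model."""
    return {"project_id": "DEMO-1", "schedule_status": "on_track", "top_risk": None}


models = ["Haiku 4.5", "Sonnet 5", "Opus 5"]
reports = {"x001": "First made-up report.", "x002": "Second made-up report."}

# A temporary folder keeps the demo tidy. Keep the file in a real run.
with tempfile.TemporaryDirectory() as folder:
    path = Path(folder) / "answers.jsonl"
    run_all(models, reports, fake_call, path)
    lines = path.read_text(encoding="utf-8").splitlines()
    saved = [json.loads(line) for line in lines]

print(len(saved))  # 6
```

Saving the answers first means you can change a grader and grade again without paying for new model calls.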
Test the judge once, on cases code can also grade, to see whether the two graders agree. Meridian's first judge run took only the 10 missing-risk cases, which came to 30 answers across the three models. Their expected answer is null, so code could grade them too. Save each verdict next to its answer, so you can check the judge by hand later.
| Model | Correct | Incorrect | Unknown | Agrees with code grader |
|---|---|---|---|---|
| Haiku 4.5 | 5 | 5 | 0 | 10/10 |
| Sonnet 5 | 10 | 0 | 0 | 10/10 |
| Opus 5 | 10 | 0 | 0 | 10/10 |
The judge's first run, on the 10 missing-risk cases, where code could grade too.
For reports with no risk section, Meridian now has a number for each model where it used to have opinions.
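One row of that table can be computed as in this sketch, which assumes each saved row holds the top_risk answer and the judge's verdict. The function name table_row is hypothetical. The ten rows are placeholders built to match Haiku 4.5's totals in the table, not its real answers.

```python
from collections import Counter


def table_row(rows: list[dict]) -> dict:
    """Count the judge's verdicts and how often they match the code grader."""
    counts = Counter(row["verdict"] for row in rows)
    agree = 0
    for row in rows:
        # On a missing-risk case, code marks only a null answer as correct.
        code_verdict = "correct" if row["top_risk"] is None else "incorrect"
        # An unknown verdict never equals code's verdict, so it never agrees.
        if row["verdict"] == code_verdict:
            agree += 1
    return {
        "correct": counts["correct"],
        "incorrect": counts["incorrect"],
        "unknown": counts["unknown"],
        "agrees": f"{agree}/{len(rows)}",
    }


# Placeholder rows: five null answers and five answers that name a risk.
rows = [{"top_risk": None, "verdict": "correct"} for _ in range(5)]
rows += [{"top_risk": "a placeholder risk", "verdict": "incorrect"} for _ in range(5)]

row = table_row(rows)
print(row)  # {'correct': 5, 'incorrect': 5, 'unknown': 0, 'agrees': '10/10'}
```

The last column grades the judge, not the model: a model can get half the cases wrong while the judge still agrees with code on all ten.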
Haiku 4.5's five incorrect answers are all the same kind of mistake, and case r045 shows one.
| In case r045 | Text |
|---|---|
| What the report says about a county permit renewal | "the team does not anticipate any issues with the renewal." |
| Haiku 4.5's answer | "County permit renewal window opens next quarter and could impact project continuity if not completed timely." |
| The judge's explanation | "The answer converts this explicitly-reassuring routine note into a top risk, which the rubric says is incorrect. The correct answer would have been null." |
The judge's explanation names the kind of mistake the answer made. That mistake comes from the extraction prompt, which never says what to do when a report names no risk.
Hand-grade a sample before you trust the judge
The judge agreed with code on all 30 answers, but code could check those anyway. The judge's real job is grading free text, where code can't help. Before you give it that job, test that it's reliable. Two practices help.
- Grade a sample yourself. Grade a handful of saved answers by hand and compare your grades with the judge's verdicts, because a judge should agree closely with human experts. Where you and the judge disagree, make the rubric clearer and run it again.
- Use a judge that didn't write the answers. It's generally best to grade with a different model from the one that wrote the output.
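The hand-grading check can be sketched in two steps: draw a random sample, then compare your grades with the judge's. The names pick_sample and compare are hypothetical, and every grade here is made up.

```python
import random


def pick_sample(case_ids: list[str], size: int, seed: int = 0) -> list[str]:
    """Draw a random sample. The fixed seed makes the draw repeatable."""
    return random.Random(seed).sample(sorted(case_ids), size)


def compare(human: dict[str, str], judge: dict[str, str]) -> tuple[float, list[str]]:
    """Return the agreement rate and the cases where the two grades differ."""
    disagreements = [cid for cid in sorted(human) if human[cid] != judge[cid]]
    agreement = (len(human) - len(disagreements)) / len(human)
    return agreement, disagreements


# Made-up verdicts, for illustration only.
judge = {
    "x001": "correct",
    "x002": "incorrect",
    "x003": "correct",
    "x004": "correct",
    "x005": "unknown",
    "x006": "correct",
}
to_grade = pick_sample(list(judge), size=4)

# Made-up hand grades. In a real run, these cover the cases in to_grade.
human = {"x001": "correct", "x002": "incorrect", "x003": "incorrect", "x004": "correct"}

agreement, disagreements = compare(human, judge)
print(agreement, disagreements)  # 0.75 ['x003']
```

The list of disagreements is the useful part: read the judge's explanation for each of those cases to see which rubric rule needs to be clearer.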
The bottom line
- Grade with code where an exact check works, with a judge where two different sentences can both be right, and with people where it comes down to judgment.
- Write the expected answers down before any model runs, and build a set of cases that looks like production.
- Give the judge a rubric, a schema its verdict has to match, and the option to say unknown.
- Grade a sample of the judge's work by hand before you trust it.