Claude Academy
Quiz 1 of 1 · Introduction to evals
Course quiz
Quiz · 10 min

Before launch
  When to use what model
  Build a minimum viable eval
  Iterate the prompt before you upgrade the model

After launch
  Evals in production: CI, batch, and drift

Quiz and next steps
  Course quiz
  Completion badge