Evals in production: CI, batch, and drift

Lesson 4 · 10 min

An eval still has work to do after launch. On every pull request, it catches a prompt change that breaks cases before a customer gets a wrong answer. It also grades live traffic to catch drift, a slow drop in accuracy that comes as real inputs change.

The demo in this video was recorded in August 2026. It ran on Claude Haiku 4.5, Claude Sonnet 5, and Claude Opus 5. Results will differ on newer models. Each lesson's demo is a separate eval run, so its scores and costs won't match those in other lessons.

Your eval still runs after launch, because two things keep changing. Your team will edit the prompt, and an edit can break answers that were right. Real inputs change too, until they stop looking like the ones you tested. So the eval runs on every edit before it ships, and on live traffic after.

This lesson follows Meridian, a fictional engineering consultancy whose prompt reads each monthly project report and returns three fields: the project ID, the schedule status, and the top risk. Meridian's eval has 50 cases. Each case is a report plus the answer you expect for it, and all 50 together make up the full suite.
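
To make "a report plus the answer you expect" concrete, here is one way a case could look in code. It's a minimal sketch: the sample report and the failed_fields helper are hypothetical, and exact matching stands in for whatever grading Meridian's script really does.

```python
# The three fields the prompt returns.
FIELDS = ("project_id", "schedule_status", "top_risk")

# A made-up case: the input to send plus the answer we expect back.
case = {
    "id": "demo-1",
    "prompt": "Project P-100 is two weeks behind. Top risk: late steel delivery.",
    "expected": {
        "project_id": "P-100",
        "schedule_status": "delayed",
        "top_risk": "late steel delivery",
    },
}


def failed_fields(case: dict, answer: dict) -> list:
    """Return the fields where the answer is absent or differs from the expected value."""
    expected = case["expected"]
    return [f for f in FIELDS if f not in answer or answer[f] != expected[f]]


answer = {
    "project_id": "P-100",
    "schedule_status": "on_track",
    "top_risk": "late steel delivery",
}
print(failed_fields(case, answer))  # prints ['schedule_status']
```

A case passes when the list comes back empty. Exact matching suits the ID and the status, but a free-text field like the top risk may need a looser comparison.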

These four steps keep Meridian's eval working after launch:

  1. Run a few cases on every pull request.
  2. Keep a pull request from merging until it passes.
  3. Run the full suite as one batch.
  4. Grade a sample of live traffic every night.

Run a few cases on every pull request

Add a workflow to CI, short for continuous integration, and have it run on each pull request. The workflow runs a smoke eval, a subset of the full suite small enough to finish while you wait. Its score passes or fails a check on the pull request. Meridian picks 10 of its 50 cases to cover every kind of report, and runs them on Claude Haiku 4.5 in about a minute.
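
You can pick those cases by hand, or take them in turn from each kind of report so no kind gets left out. This sketch does the second, using each case's category. The round-robin selection is illustrative, not Meridian's method.

```python
from collections import defaultdict
from itertools import chain, zip_longest


def pick_smoke_cases(cases: list, size: int = 10) -> list:
    """Take one case per kind in turn until `size` cases are picked."""
    by_kind = defaultdict(list)
    for case in cases:
        by_kind[case["category"]].append(case)
    if len(by_kind) > size:
        raise ValueError("size is too small to cover every kind of report")

    # Each round holds one case from every kind, padded with None once a kind runs out.
    rounds = zip_longest(*by_kind.values())
    ordered = [c for c in chain.from_iterable(rounds) if c is not None]
    return ordered[:size]


# A suite of 50 cases, split like Meridian's, in which one kind dominates.
kinds = ["typical"] * 30 + ["multi_project"] * 10 + ["missing_risk"] * 10
suite = [{"id": f"c{i:02d}", "category": kind} for i, kind in enumerate(kinds)]
smoke = pick_smoke_cases(suite)
```

The selection is deterministic, so every pull request runs the same 10 cases and a change in score points to the edit, not to a different sample.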

The threshold is the lowest passing score. Meridian's is 88%, so at least nine of the ten cases have to pass: nine scores 90%, and eight scores only 80%. The workflow does four tasks, in this order:

  1. Run the eval script and save what it returns as JSON.
  2. Score those results against the threshold.
  3. Comment on the pull request with the results.
  4. Fail the check if the score is below the threshold.
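
The scoring behind tasks 2 to 4 fits in one function. This is a minimal sketch, assuming the saved JSON is a list of objects with hypothetical id and passed keys. The function name and the comment wording are also made up for illustration.

```python
import json

THRESHOLD = 0.88


def score_results(results_json: str, threshold: float = THRESHOLD) -> tuple:
    """Return the pull request comment and an exit code (0 passes, 1 fails)."""
    results = json.loads(results_json)  # assumed shape: [{"id": ..., "passed": ...}]
    if not results:
        return "Prompt eval ran no cases.", 1  # an empty run should never pass

    failed = [r["id"] for r in results if not r["passed"]]
    passed = len(results) - len(failed)
    score = passed / len(results)

    lines = [
        f"Prompt eval: {score:.0%} "
        f"({passed} of {len(results)} passed, threshold {threshold:.0%})"
    ]
    lines += [f"- failed: {case_id}" for case_id in failed]
    return "\n".join(lines), 0 if score >= threshold else 1


# A made-up run in which 8 of 10 cases pass.
run = [{"id": f"c{i}", "passed": i < 8} for i in range(10)]
comment, exit_code = score_results(json.dumps(run))
```

Returning the comment and the exit code separately lets CI post the comment first and fail the check afterward, so a failing run still explains itself.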

Meridian uses GitHub Actions for this, but any CI system that can run your eval script can do the same four tasks.
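
A workflow for the four tasks might look like the sketch below. It isn't Meridian's file: run_eval.py, score.py, the job name, and the secret name are hypothetical. It assumes run_eval.py prints JSON, and that score.py prints the comment text and exits nonzero when the score is below the threshold.

```yaml
name: prompt-eval
on: pull_request

permissions:
  contents: read
  pull-requests: write  # needed to post the comment

jobs:
  smoke-eval:  # hypothetical job name, shown as the check on the pull request
    runs-on: ubuntu-latest
    steps:
      - uses: actions/checkout@v6
      - uses: actions/setup-python@v5
        with:
          python-version: "3.12"
      - run: pip install anthropic

      - name: Run the eval and save JSON
        run: python run_eval.py > results.json  # hypothetical script
        env:
          ANTHROPIC_API_KEY: ${{ secrets.ANTHROPIC_API_KEY }}

      - name: Score against the threshold
        id: score
        continue-on-error: true  # keep going so the comment still gets posted
        run: python score.py results.json > comment.md  # hypothetical script

      - name: Comment on the pull request
        run: gh pr comment ${{ github.event.pull_request.number }} --body-file comment.md
        env:
          GH_TOKEN: ${{ github.token }}

      - name: Fail the check on a low score
        if: steps.score.outcome == 'failure'
        run: exit 1
```

GitHub doesn't pass repository secrets to workflows triggered by pull requests from forks, so this sketch assumes branches in the same repository.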

Keep a pull request from merging until it passes

Turn on a branch protection rule that makes the smoke eval a required check, one that must pass before a pull request can merge. The rule belongs to the branch, not the workflow file, and without it a red X is just a warning.
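
You can set the rule in the repository settings or through GitHub's REST API. This sketch only builds the API request. The owner, repository, check name, and token are hypothetical placeholders, and the check name has to match the name your CI job reports.

```python
import json
import urllib.request


def protection_request(owner: str, repo: str, branch: str, check: str, token: str):
    """Build a request that makes `check` required on `branch`."""
    body = {
        "required_status_checks": {"strict": False, "contexts": [check]},
        "enforce_admins": True,  # apply the rule to admins too
        "required_pull_request_reviews": None,  # null turns review rules off
        "restrictions": None,  # null turns push restrictions off
    }
    return urllib.request.Request(
        f"https://api.github.com/repos/{owner}/{repo}/branches/{branch}/protection",
        data=json.dumps(body).encode(),
        method="PUT",
        headers={
            "Accept": "application/vnd.github+json",
            "Authorization": f"Bearer {token}",
        },
    )


# Hypothetical values. Nothing is sent until you call urllib.request.urlopen(request).
request = protection_request("example-org", "example-repo", "main", "smoke-eval", "TOKEN")
```

This call overwrites the branch's protection settings, so copy any review rules or restrictions you already have into the body before sending it.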

At Meridian, an engineer opens a pull request called "Simplify extraction prompt" that drops two rules. One told Claude to return null when a report gives no top risk, and the other had Claude quote the line the risk comes from before answering.

The run scores 80%, below the 88% threshold. Both failures are missing-risk cases, reports that have no risk section, so each should have come back null, but Claude named a risk anyway.
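
A grader only catches this failure if it is strict about what counts as null. Here is a minimal sketch that parses the answer as JSON and checks its top_risk field. The sample answers are made up.

```python
import json


def missing_risk_passes(raw_answer: str) -> bool:
    """Pass only when the answer is a JSON object whose top_risk is an explicit null."""
    try:
        answer = json.loads(raw_answer)
    except json.JSONDecodeError:
        return False  # unparseable output fails the case
    if not isinstance(answer, dict):
        return False
    # JSON null parses to None. A dropped key or the string "none" does not count.
    return "top_risk" in answer and answer["top_risk"] is None


print(missing_risk_passes('{"top_risk": null}'))              # prints True
print(missing_risk_passes('{"top_risk": "budget overrun"}'))  # prints False
```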

[Screenshot: a github-actions comment on the pull request. Prompt eval at 80%, 8 of 10 cases passed, below the 88% threshold, with the two failing missing-risk cases listed.]

The smoke eval scores 80% and falls short of the 88% threshold, because in two missing-risk cases Claude named a risk the report never gives.

The red check keeps the merge button grey, and its comment shows the engineer which cases broke: r041 and r042. Once the prompt is fixed and pushed, the check goes green and the merge can go ahead, so no customer ever sees the broken prompt.

[Screenshot: the same pull request after the fix. Prompt eval at 100%, all checks have passed, and the merge button is enabled.]

After the fix, every case passes and the score is 100%, so the merge is no longer blocked.

Run the full suite as one batch

Run the full suite whenever you change the prompt or the model, and send it through the Batch API. Meridian's eval compares Haiku 4.5, Claude Sonnet 5, and Claude Opus 5, so its batch holds 150 requests: all 50 cases on each of the three models. The Batch API charges half the usual price for input and output tokens, and you collect the answers later, usually within the hour.

| Model     | Standard price | Batch API price |
|-----------|----------------|-----------------|
| Haiku 4.5 | $0.0468        | $0.0234         |
| Sonnet 5  | $0.1301        | $0.0650         |
| Opus 5    | $0.3432        | $0.1716         |

Standard and Batch API prices for one pass through Meridian's 50 cases on each model, as of August 2026. Current prices may differ.
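
Adding up those prices gives the cost of one full run of all 150 requests. This is only arithmetic on the rounded figures above, so treat the totals as approximate. The variable names are illustrative.

```python
from decimal import Decimal

# (standard, batch) price in dollars for one pass through 50 cases, as listed above.
PRICES = {
    "Haiku 4.5": (Decimal("0.0468"), Decimal("0.0234")),
    "Sonnet 5": (Decimal("0.1301"), Decimal("0.0650")),
    "Opus 5": (Decimal("0.3432"), Decimal("0.1716")),
}

standard_total = sum(standard for standard, _ in PRICES.values())
batch_total = sum(batch for _, batch in PRICES.values())

print(standard_total, batch_total)  # prints 0.5201 0.2600
```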

Batch the requests no one is waiting on, and use standard requests when someone is. Only the smoke eval, which a merge waits on, stays on client.messages.create(...).

The eval script needs two changes.

Label each request with a custom_id. Results can arrive in any order, so you match them by this label. It has to be unique in the batch, at most 64 characters long, and made only of letters, digits, hyphens, and underscores. Each case goes to three models, so join the case ID to the model, as in r041_claude-haiku-4-5.

python
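import anthropic

client = anthropic.Anthropic()  # reads ANTHROPIC_API_KEY from the environment

# The eval script defines MODELS (three model IDs) and CASES (dicts with "id" and "prompt").
batch = client.messages.batches.create(
    requests=[
        {
            # Unique per case and model, so results can be matched in any order.
            "custom_id": f"{case['id']}_{model}",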
            "params": {
                "model": model,
                "max_tokens": 1024,
                "messages": [{"role": "user", "content": case["prompt"]}],
            },
        }
        for model in MODELS
        for case in CASES
    ]
)

Read request_counts after the batch ends and before you score. It counts how many requests succeeded, errored, were canceled, or expired, which shows when a run came back short. A batch not done within 24 hours expires, and an expired request costs nothing but has no answer.

python
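import time

# Results are available only after the batch ends, so poll until it does.
while (batch := client.messages.batches.retrieve(batch.id)).processing_status != "ended":
    time.sleep(60)
print(batch.request_counts)

# Keep only the requests that succeeded, keyed by their custom_id.
answers = {}
for result in client.messages.batches.results(batch.id):
    if result.result.type == "succeeded":
        answers[result.custom_id] = result.result.message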
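
The counts tell you how many requests came back without an answer, but not which ones. One way to find them, sketched here with a hypothetical split_by_model helper, a placeholder second model name, and plain strings in place of message objects, is to rebuild each expected label and look it up.

```python
def split_by_model(answers: dict, case_ids: list, models: list) -> tuple:
    """Group answers by model and list the custom_ids that have no answer."""
    by_model = {model: {} for model in models}
    missing = []
    for model in models:
        for case_id in case_ids:
            custom_id = f"{case_id}_{model}"  # same format used to build the batch
            if custom_id in answers:
                by_model[model][case_id] = answers[custom_id]
            else:
                missing.append(custom_id)
    return by_model, missing


# Made-up answers. "model-b" is a placeholder, and one of its requests has no answer.
sample_answers = {
    "r041_claude-haiku-4-5": "answer 1",
    "r042_claude-haiku-4-5": "answer 2",
    "r041_model-b": "answer 3",
}
by_model, missing = split_by_model(
    sample_answers, ["r041", "r042"], ["claude-haiku-4-5", "model-b"]
)
print(missing)  # prints ['r042_model-b']
```

Resend the missing requests before you score. Otherwise the models are graded on different cases and their scores can't be compared.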

Grade a sample of live traffic every night

Every night, grade a small sample of live traffic, the real requests your app handles. The full suite only knows the reports you had when you built it. If a new client starts sending reports in a format none of your cases covers, CI stays green while the answers get worse. That slow loss of accuracy is drift.

Here's how:

  1. Sample. Pick between 1% and 5% of live traffic.
  2. Grade the sample with an LLM judge, a second model that scores each answer against a rubric of written rules. It sees only the report, Claude's answer, and the rubric, so it doesn't need expected answers, which live traffic lacks. Still, read a few answers yourself now and then, because a judge needs checking by a person too.
  3. Alert only on a real drop, meaning a night's score more than two standard deviations below the trailing baseline, the average of recent nights. A drop that large is bigger than the usual change from one night to the next.
  4. Make a case of each answer the judge marks incorrect. Write its expected answer, then add the case to the full suite, because cases from real failures keep the suite close to real use.
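
Steps 1, 2, and 4 might fit together as in this sketch. The rubric text, the record keys, the one-word verdict, and the hash-based sampling are all assumptions. The judge is passed in as a plain function, so a real model call can replace the stand-in used here.

```python
import hashlib

# Hypothetical rubric. A real one would spell out a rule for each field.
RUBRIC = (
    "Reply CORRECT if the answer is supported by the report and gives null "
    "when the report names no top risk. Otherwise reply INCORRECT."
)


def in_sample(request_id: str, rate: float) -> bool:
    """Hash the ID to a fraction between 0 and 1, so the same ID always gets the same decision."""
    digest = hashlib.sha256(request_id.encode()).digest()
    return int.from_bytes(digest[:8], "big") / 2**64 < rate


def grade_night(traffic: list, judge, rate: float = 0.02) -> tuple:
    """Return the night's score (None if nothing was sampled) and draft cases."""
    sample = [r for r in traffic if in_sample(r["id"], rate)]
    drafts = []
    for record in sample:  # assumed keys: "id", "report", "answer"
        prompt = f"{RUBRIC}\n\nReport:\n{record['report']}\n\nAnswer:\n{record['answer']}"
        if judge(prompt).strip().upper() != "CORRECT":
            # A person fills in the expected answer before this joins the full suite.
            drafts.append({"id": record["id"], "report": record["report"], "expected": None})
    score = (len(sample) - len(drafts)) / len(sample) if sample else None
    return score, drafts


def stand_in_judge(prompt: str) -> str:
    """Fake judge for the example. It rejects one known bad answer."""
    return "INCORRECT" if prompt.endswith("invented risk") else "CORRECT"


traffic = [
    {"id": "live-1", "report": "report one", "answer": "supported risk"},
    {"id": "live-2", "report": "report two", "answer": "invented risk"},
]
score, drafts = grade_night(traffic, stand_in_judge, rate=1.0)  # sample everything
```

Any reply other than CORRECT becomes a draft, so a garbled verdict gets a human look instead of counting as a pass.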

Live traffic shows you what the full suite misses, and each failure you add narrows that gap. Treat the 1 to 5% and the two standard deviations as starting points to tune for your own traffic.
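
The alert rule is easier to tune when its settings are parameters. This is a minimal sketch, assuming a 14-night window and the sample standard deviation. The function name and the nightly scores are made up.

```python
from statistics import mean, stdev


def should_alert(tonight: float, history: list, k: float = 2.0, window: int = 14) -> bool:
    """True when tonight is more than k standard deviations below the trailing baseline."""
    recent = history[-window:]  # earlier nights only, tonight is not included
    if len(recent) < 2:
        return False  # not enough nights to estimate a spread
    return tonight < mean(recent) - k * stdev(recent)


# Made-up scores: baseline 0.92, standard deviation about 0.016, cutoff about 0.887.
history = [0.90, 0.92, 0.94, 0.92, 0.90, 0.94, 0.92]
print(should_alert(0.90, history))  # prints False
print(should_alert(0.85, history))  # prints True
```

A trailing baseline follows the scores down, so a very gradual decline may never trip it. A longer window makes that less likely.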

The bottom line

  1. Have a smoke eval run on each pull request, and let its score pass or fail the check.
  2. Make that check required, so a low score really does stop the merge.
  3. Run the full suite as a batch, because no one is waiting for it and a batch costs half as much.
  4. Grade a nightly sample of live traffic, alert when the score drops further than usual, and turn every failure into a new case in the full suite.