Iterate the prompt before you upgrade the model
When a model scores below your accuracy floor, read its failures and fix the prompt before you pay for a bigger model. Then rerun the same cases. In this lesson's example, doing so lifts the cheapest of the three Claude models Meridian tested from 84% to 100%.
The demo in this video was recorded in August 2026. It ran on Claude Haiku 4.5, Claude Sonnet 5, and Claude Opus 5. Results will differ on newer models. Each lesson's demo is a separate eval run, so its scores and costs won't match those in other lessons.
A low eval score says a model got too many cases wrong, but not whether the model or your prompt is to blame.
Check the prompt first, because a bigger model raises the price of every request you send after the switch. Changing the prompt takes a few minutes, and you can test the change right away.
Meridian, a fictional engineering consultancy, has one prompt that pulls three fields out of each monthly project report: the project ID, the schedule status, and the top risk. Its eval is a test of 50 cases, each a report paired with its expected answer.
Claude Sonnet 5 and Claude Opus 5 got all 50 right. Claude Haiku 4.5 costs the least of the three, but it got only 84%. That falls short of Meridian's accuracy floor, the 90% a model must reach before Meridian uses it.
Before Meridian spends more on a bigger model, it works through five steps:
- Read the failed cases and find what they share.
- Choose fixes for the unsupported answers.
- Write the changes into the prompt.
- Rerun all 50 cases on all three models.
- Check every column, then decide on an upgrade.
Read the failed cases and find what they share
Sort the failed cases by the kind of report each one is and by the field it got wrong. A score counts the failures but can't explain them. Reading what failed shows you what went wrong and why, and that's how you learn whether to blame the model or the prompt.
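
The sort can be a short script. This is a minimal sketch, assuming each eval result records its kind of report, its expected answer, and the model's answer as dictionaries. The `group_failures` helper and the sample records are hypothetical, and exact matching stands in for whatever grader your eval uses.

```python
from collections import Counter

FIELDS = ("project_id", "schedule_status", "top_risk")


def group_failures(results):
    """Count wrong fields, keyed by (kind of report, field)."""
    counts = Counter()
    for result in results:
        for field in FIELDS:
            # Assumption: exact match. Free-text fields may need a looser grader.
            if result["actual"].get(field) != result["expected"].get(field):
                counts[(result["kind"], field)] += 1
    return counts


# Hypothetical results, trimmed to the fields that differ.
results = [
    {"kind": "missing_risk", "expected": {"top_risk": None},
     "actual": {"top_risk": "Permit renewal"}},
    {"kind": "missing_risk", "expected": {"top_risk": None},
     "actual": {"top_risk": "Staff turnover"}},
    {"kind": "typical", "expected": {"schedule_status": "delayed"},
     "actual": {"schedule_status": "on_track"}},
]

for (kind, field), count in group_failures(results).most_common():
    print(kind, field, count)
# missing_risk top_risk 2
# typical schedule_status 1
```

The largest group is usually the one to read first.
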
Meridian's 50 cases are 30 typical reports, 10 that cover several projects, and 10 missing-risk cases, where the report has no risk section. The table shows how Haiku 4.5 did with the old prompt, the one Meridian started with.
| Kind of report | Cases | Failed | Field that failed |
|---|---|---|---|
| Typical | 30 | 3 | schedule_status |
| Multi-project | 10 | 0 | none |
| Missing risk | 10 | 5 | top_risk |
Haiku 4.5 with the old prompt failed 8 of the 50 cases.
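
A quick check of the arithmetic, using only the counts in the table and assuming every case counts equally, shows how far the score sits from the floor:

$$
\text{overall} = \frac{(30 - 3) + (10 - 0) + (10 - 5)}{50} = \frac{42}{50} = 84\%
$$

A 90% floor on 50 cases needs 45 correct answers. Fixing only the five missing-risk failures, with nothing else changing, would give 47 of 50, or 94%.
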
Five of the eight failures are missing-risk cases, all on top_risk. Each should have come back null, but the model wrote a sentence naming a risk every time. Case r045 is one of them.
| Case r045 | |
|---|---|
| What the report says about the permit | "the team does not anticipate any issues with the renewal." |
| Expected answer | null |
| The answer that came back | "County permit renewal window opens next quarter and could impact project continuity if not completed timely." |
The permit gets only a routine note, and the report itself says no trouble is expected, yet the model picked it as the top risk.
The old prompt's top_risk line ended in "or null", which allowed null but never told the model when it applies. When failures cluster on one kind of report and one field, they usually share a cause, and here the prompt left something out.
Choose fixes for the unsupported answers
Pick your fixes from five standard ways to make unsupported answers rarer. An unsupported answer, one the document doesn't back up, is also called a hallucination. The first three ways below are basic steps that make hallucinations rarer.
- Let it say "I don't know." Tell the model what to return when the document doesn't hold the answer, which for Meridian is null.
- Quote before answering. Have the model pull out the sentence that supports its answer first, and then answer from that sentence.
- Cite back to the document. After the model answers, have it find a quote that supports each claim and take back any claim it can't support. A person can then check every claim that's left.
- Add a verification pass. Send a second request whose job is to check the answer the first request gave.
- Restrict outside knowledge. Tell the model to answer from the document alone and to leave out what it learned in training.
Meridian uses the first two. The first fills exactly the gap that step 1 found, and the second ties every answer to a sentence in the report. Each takes only a line or two added to the prompt Meridian already has.
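
A verification pass, by contrast, needs code as well as prompt text. One possible sketch follows, assuming `call_model` is a hypothetical function that sends a prompt and returns the reply as a string. The `verify_risk` helper and the wording of the check are illustrative, not Meridian's.

```python
def verify_risk(call_model, report, risk):
    """Keep a risk only if a second request says the report supports it."""
    if risk is None:
        return None  # Nothing was claimed, so skip the second request.
    # Hypothetical wording for the checking prompt.
    prompt = (
        "Does the report state the risk below? Answer yes or no.\n"
        f"<report>\n{report}\n</report>\n"
        f"<risk>{risk}</risk>"
    )
    verdict = call_model(prompt).strip().lower()
    return risk if verdict.startswith("yes") else None


def fake_model(prompt):
    """Hypothetical stand-in for a real API call. Always rejects the claim."""
    return "No"


report = "The team does not anticipate any issues with the renewal."
print(verify_risk(fake_model, report, "Permit renewal may slip"))  # None
```

Every non-null answer costs a second request here, which is a reason to try the prompt-only fixes first.
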
Write the changes into the prompt
State in the prompt when null is the right answer, and ask for the quote ahead of the answer. The new prompt is Meridian's old prompt with both changes made.
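
This sketch shows one way to word the two changes. It is not Meridian's actual prompt: the wording, the `<report>` tags, and the `build_prompt` helper are all assumptions. Only the `<source>` tag, the none-then-null rule, and the three field names come from the course.

```python
# Hypothetical wording throughout, not Meridian's actual prompt.

# Change 1: ask for the quote ahead of the answer.
QUOTE_FIRST = (
    "First, quote the sentence that states the top risk inside "
    "<source></source> tags. If no sentence states a risk, write "
    "<source>none</source>."
)

# Change 2: say when null is the right answer.
NULL_RULE = "If you wrote <source>none</source>, set top_risk to null."


def build_prompt(report):
    """Join the instructions and the report into one prompt string."""
    return "\n\n".join([
        "Extract three fields from the project report.",
        QUOTE_FIRST,
        "Then return only a JSON object with the keys project_id, "
        "schedule_status, and top_risk. " + NULL_RULE,
        f"<report>\n{report}\n</report>",
    ])


print(build_prompt("The team does not anticipate any issues with the renewal."))
```
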
Take case r045 again. The model now has to point to a sentence that shows a risk, and the report's own words show none: "the team does not anticipate any issues with the renewal." When a report holds no sentence like that, the new prompt says what to return: <source>none</source>, then null.
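
A quote is also something code can check. A minimal sketch, assuming the response holds one `<source>` tag and the model quotes the report word for word; `quote_is_in_report` and the sample strings are hypothetical.

```python
import re


def quote_is_in_report(response, report):
    """True if the quoted source is "none" or appears in the report."""
    match = re.search(r"<source>(.*?)</source>", response, re.DOTALL)
    if match is None:
        return False  # The model skipped the quote.
    # Collapse runs of whitespace so line breaks don't block a match.
    quote = " ".join(match.group(1).split()).strip('"')
    if quote.lower() == "none":
        return True
    # Assumption: quotes are verbatim, so a substring test is enough.
    return bool(quote) and quote in " ".join(report.split())


report = "The team does not anticipate any issues with the renewal."
honest = '<source>none</source>{"top_risk": null}'
made_up = '<source>The permit may lapse.</source>{"top_risk": "Permit"}'
print(quote_is_in_report(honest, report))   # True
print(quote_is_in_report(made_up, report))  # False
```

This catches invented quotes. It can't tell whether a real quote actually states a risk, so the eval still has to grade the answer.
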
Your code has one new job too. Since the quote now comes first in the response, the whole text is no longer valid JSON, and json.loads on it fails. Parse only what follows the closing </source> tag.

    import json
    answer = json.loads(text.split("</source>")[-1])  # text: the full response

Rerun all 50 cases on all three models
Rerun the eval with the new prompt, keeping the same 50 cases and the same three models.
| Prompt | Typical | Multi-project | Missing risk | Overall |
|---|---|---|---|---|
| Old prompt | 90% | 100% | 50% | 84% |
| New prompt | 100% | 100% | 100% | 100% |
The share of cases Haiku 4.5 got right, with the old prompt and with the new prompt.
None of the five unsupported answers recurred, and Haiku 4.5 now scores above the accuracy floor.
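
A rerun that fills in columns like these can be sketched as a loop that holds the cases fixed and changes only the prompt. Here `run_case` is a hypothetical function that sends one request and returns the parsed answer; `score`, the stub, and the two sample cases are assumptions too.

```python
from collections import Counter


def score(run_case, model, prompt, cases):
    """Return the share of correct answers per kind of report and overall."""
    right, total = Counter(), Counter()
    for case in cases:
        # Assumption: exact match against the expected answer.
        ok = run_case(model, prompt, case["report"]) == case["expected"]
        for column in (case["kind"], "overall"):
            total[column] += 1
            right[column] += int(ok)
    return {column: right[column] / total[column] for column in total}


def fake_run_case(model, prompt, report):
    """Hypothetical stub: names a risk unless the new prompt finds none."""
    if prompt == "new" and "Risk:" not in report:
        return None
    return "flooding"


cases = [
    {"kind": "typical", "report": "Risk: flooding", "expected": "flooding"},
    {"kind": "missing_risk", "report": "All is well", "expected": None},
]

for prompt in ("old", "new"):
    print(prompt, score(fake_run_case, "any-model", prompt, cases))
# old {'typical': 1.0, 'overall': 0.5, 'missing_risk': 0.0}
# new {'typical': 1.0, 'overall': 1.0, 'missing_risk': 1.0}
```

Wrap the same call in a loop over model names to cover all three models.
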
In the next table, run cost is the price of one model's pass through all 50 cases, and cost per completed task divides that by the number of correct answers.
| Model | Typical | Multi-project | Missing risk | Overall | Run cost | Cost per completed task |
|---|---|---|---|---|---|---|
| Haiku 4.5 | 100% | 100% | 100% | 100% | $0.0468 | $0.0009 |
| Sonnet 5 | 100% | 100% | 100% | 100% | $0.1250 | $0.0025 |
| Opus 5 | 100% | 100% | 100% | 100% | $0.3040 | $0.0061 |
All three models with the new prompt across 50 cases, against a 90% accuracy floor, at August 2026 standard prices. Check current prices before you rely on these costs.
Every model now clears the floor, so you choose on cost per completed task, and Haiku 4.5's is the lowest.
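
That choice can be written as a two-step rule: drop the models below the floor, then take the lowest cost per completed task. In this sketch the numbers come from the table, while the `cheapest_passing` helper and the data layout are assumptions.

```python
# Assumed layout: model name -> (correct answers, run cost in dollars).
runs = {
    "Haiku 4.5": (50, 0.0468),
    "Sonnet 5": (50, 0.1250),
    "Opus 5": (50, 0.3040),
}


def cheapest_passing(runs, cases=50, floor=0.90):
    """Return the passing model with the lowest cost per completed task."""
    passing = {
        model: cost / correct
        for model, (correct, cost) in runs.items()
        if correct / cases >= floor
    }
    # None means no model cleared the floor.
    return min(passing, key=passing.get) if passing else None


for model, (correct, cost) in runs.items():
    print(f"{model}: ${cost / correct:.4f}")
# Haiku 4.5: $0.0009
# Sonnet 5: $0.0025
# Opus 5: $0.0061
print(cheapest_passing(runs))  # Haiku 4.5
```
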
Check every column, then decide on an upgrade
Look at every column in both runs, not only the one you set out to fix. A change that helps one kind of case can break another, so check for that after every change.
Count the unsupported answers and any correct answers that turned wrong. Meridian lost none of its correct answers.
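
An overall score can hide a fix and a new failure that cancel out, so compare the runs case by case. A minimal sketch, assuming each run maps a case ID to whether it passed; `compare_runs` and every ID except r045 are hypothetical.

```python
def compare_runs(old, new):
    """Return the cases that were fixed and the cases that turned wrong."""
    # Assumption: both runs cover the same case IDs.
    fixed = sorted(case for case in old if not old[case] and new[case])
    broken = sorted(case for case in old if old[case] and not new[case])
    return fixed, broken


# Hypothetical results: both runs pass two of three cases.
old = {"r045": False, "case_a": True, "case_b": True}
new = {"r045": True, "case_a": True, "case_b": False}

print(compare_runs(old, new))  # (['r045'], ['case_b'])
```
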
The three typical cases that failed on schedule_status passed this time, though no change touched that field's line. A model can answer the same case differently from one run to the next, so run every setup two or more times before you trust a score.
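
One way to read repeated runs is to report the range of scores and list the cases whose result changed. This sketch assumes each run of one setup maps a case ID to whether it passed; `summarize_repeats` and the sample results are hypothetical.

```python
def summarize_repeats(runs):
    """Return the lowest score, the highest score, and the unstable cases."""
    scores = [sum(run.values()) / len(run) for run in runs]
    # A case is unstable if it passed in some runs and failed in others.
    unstable = sorted(
        case for case in runs[0] if len({run[case] for run in runs}) > 1
    )
    return min(scores), max(scores), unstable


# Hypothetical results from two runs of the same model and prompt.
runs = [
    {"a": True, "b": True, "c": False, "d": True},
    {"a": True, "b": True, "c": True, "d": True},
]

print(summarize_repeats(runs))  # (0.75, 1.0, ['c'])
```

Holding the lowest score against the floor is the cautious reading.
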
Keep changing the prompt and rerunning while the score moves. If the score stops moving while it's still below your accuracy floor, the model likely lacks a capability the task needs, and that's when to upgrade.
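
That stopping rule can be sketched in a few lines. The `next_step` helper is hypothetical, and so is `patience`, which assumes the score has stopped moving once two prompt versions in a row fail to beat the best earlier one.

```python
def next_step(correct, cases=50, floor=0.90, patience=2):
    """Pick the next move from correct-answer counts, one per prompt version."""
    if correct[-1] / cases >= floor:
        return "keep the model"
    # Assumption: `patience` versions with no new best means the score stalled.
    earlier, recent = correct[:-patience], correct[-patience:]
    if earlier and max(recent) <= max(earlier):
        return "upgrade the model"
    return "revise the prompt"


print(next_step([42, 50]))  # keep the model (Haiku 4.5: 84%, then 100%)
# Hypothetical histories that stay below the floor.
print(next_step([42, 43]))          # revise the prompt
print(next_step([42, 43, 43, 42]))  # upgrade the model
```
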
The bottom line
- Start by reading the failed cases, grouped by the kind of report each one is and the field it got wrong.
- Fix what the prompt leaves out by saying what to return when the document holds no answer and by asking for the quote first.
- Rerun the same cases two or more times, and check that unsupported answers drop while no correct answer turns wrong.
- Upgrade to a bigger model only once prompt changes stop moving the score.