When to use what model
Claude's models differ in capability, speed, and cost, and you don't have to guess which one suits your task, because you can measure it. This lesson shows how, following Meridian, a fictional engineering consultancy that uses one prompt to pull three fields out of 50 project reports.
The demo in this video was recorded in August 2026. It ran on Claude Haiku 4.5, Claude Sonnet 5, and Claude Opus 5. Results will differ on newer models. Each lesson's demo is a separate eval run, so its scores and costs won't match those in other lessons.
When you pick a Claude model for a task, you probably go on instinct, or on a colleague's word. Claude's models really do differ in capability, speed, and cost, but no published comparison has ever seen your specific prompt, so none of them can tell you how a model will do on your task. The way to choose is to measure how often each model gets your task right, and only then to look at what each one costs.
It's a lot like buying a ladder to reach the top of a wall. Before you look at prices, you find out how high the wall is, because a ladder that's too short is useless at any price. Guessing won't tell you which ladders reach, so you measure them, and of those that reach, you buy the cheapest. A taller wall needs a longer ladder, and that's the right one to buy even though it costs more.
With models, you measure with an eval, a set of cases you run every model on. Each case pairs one input your prompt will see with the answer you expect back, and a person writes that answer from the input before any model runs. Each run then gets a score for how many cases the model got right.
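Here's a minimal sketch of that idea, to show how little an eval needs. The names `Case`, `score`, and `run_model`, the two sample cases, and the exact-match check are all assumptions made for illustration.

```python
from dataclasses import dataclass
from typing import Callable


@dataclass(frozen=True)
class Case:
    """Hypothetical shape of one eval case."""
    input_text: str  # one input the prompt will see
    expected: str    # written by a person before any model runs


def score(cases: list[Case], run_model: Callable[[str], str]) -> float:
    """Return the share of cases answered correctly (assumes exact match)."""
    correct = sum(run_model(case.input_text) == case.expected for case in cases)
    return correct / len(cases)


# Made-up cases, and a stand-in "model" that always gives the same answer.
cases = [
    Case("Status: on track", "on track"),
    Case("Status: delayed", "delayed"),
]
print(score(cases, lambda text: "on track"))  # 0.5
```

In a real eval, `run_model` would wrap a call to the model you're testing, and the cases would stay the same from run to run.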
This lesson follows Meridian. Each month it gets 50 project reports in Markdown, and one prompt pulls three fields out of each: the project ID, the schedule status, and the top risk. Its cases are one month's 50 reports, and what it doesn't know yet is which model should run that prompt.
Meridian works it out in five steps, which you can follow with your own prompt:
- Decide how accurate a model must be
- Score each model on the same cases
- Work out what one call costs
- Compare models by what each completed task costs
- Pick the model with the accuracy you need at the lowest cost
Decide how accurate a model must be
This is the height of the wall, and you settle it before you look at what anything costs. Your accuracy floor is the share of cases a model has to get right before you'd ship it. To set the floor, work out what one wrong answer costs you, because the more it costs, the higher your floor should be.
For Meridian, a wrong answer means someone has to check that report by hand, which takes about 5 minutes. Its engineers can absorb 5 of those checks a month, and since 5 of 50 is 10%, Meridian's floor is 90%.
A different task can push the floor much higher. Say one wrong answer costs $1,000, perhaps because it reached a client. Then the floor goes to 100%, and what the model costs hardly matters.
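Both floors come from the same arithmetic, sketched here. The function name and its parameters are hypothetical, and the sketch assumes you've already turned the cost of a wrong answer into a number of errors you can tolerate.

```python
def accuracy_floor(total_cases: int, tolerable_errors: int) -> float:
    """Hypothetical helper: the share of cases a model has to get right."""
    return (total_cases - tolerable_errors) / total_cases


# Meridian: 50 reports a month, and room for 5 manual checks.
print(accuracy_floor(50, 5))  # 0.9

# A task where no wrong answer is acceptable.
print(accuracy_floor(50, 0))  # 1.0
```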
Score each model on the same cases
A floor is just a number until you measure models against it. Run every model on the same cases with the same prompt, so that the model is the only thing that changes from one run to the next. Meridian ran its 50 reports through one prompt on three models: Claude Haiku 4.5, Claude Sonnet 5, and Claude Opus 5.
Meridian's script checks each field against the expected answer. The project ID and the schedule status must match exactly, but the top risk is a sentence, so the script compares it more loosely and allows slight changes in wording. Each case is one task, which for Meridian means pulling three fields from one report. A model completes the task only when it gets all three fields right.
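A check like that might look like the sketch here. It isn't Meridian's script: the field names, the sample values, the use of `None` for a report that states no risk, the character-level similarity from `difflib`, and the 0.8 threshold are all assumptions.

```python
from difflib import SequenceMatcher

RISK_SIMILARITY = 0.8  # assumed threshold; tune it on your own cases


def normalize(text: str) -> str:
    """Lowercase the text and collapse runs of whitespace."""
    return " ".join(text.lower().split())


def task_completed(expected: dict, actual: dict) -> bool:
    """Return True only when all three fields are right (field names are hypothetical)."""
    # These two fields must match exactly.
    for field in ("project_id", "schedule_status"):
        if actual.get(field) != expected[field]:
            return False

    want, got = expected["top_risk"], actual.get("top_risk")
    if want is None or got is None:
        # Assumption: None means the report states no risk, so both must be None.
        return want is None and got is None

    # The risk is a sentence, so allow slight changes in wording.
    similarity = SequenceMatcher(None, normalize(want), normalize(got)).ratio()
    return similarity >= RISK_SIMILARITY


# Made-up values for illustration.
expected = {
    "project_id": "P-001",
    "schedule_status": "delayed",
    "top_risk": "Steel delivery may slip two weeks.",
}
reworded = {**expected, "top_risk": "Steel delivery may slip by two weeks."}
wrong_status = {**expected, "schedule_status": "on track"}

print(task_completed(expected, reworded))      # True
print(task_completed(expected, wrong_status))  # False
```

Character similarity catches small edits but not a full paraphrase, so read a few of the risks it rejects before you trust the threshold.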
Of the 50 cases, 30 are typical reports, 10 cover several projects at once, and 10 have no risk section. The table breaks each model's score down by those three kinds.
| Model | Typical | Multi-project | Missing risk | Overall |
|---|---|---|---|---|
| Haiku 4.5 | 90% | 100% | 50% | 84% |
| Sonnet 5 | 100% | 100% | 100% | 100% |
| Opus 5 | 100% | 100% | 100% | 100% |
Share of cases each model got right, by kind of report, with the same prompt and a floor of 90%
Sonnet 5 and Opus 5 both got all 50 right. Haiku 4.5 got 42 of 50, which is 84%, so on this task and with this prompt it doesn't clear the floor.
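One way to produce a breakdown like that is sketched here, using Haiku 4.5's row. The counts are worked back from the table's percentages (90% of 30 is 27, and 50% of 10 is 5), while the function name and the way results are stored are assumptions.

```python
from collections import defaultdict


def score_by_kind(results: list[tuple[str, bool]]) -> dict[str, float]:
    """Hypothetical helper: share of completed tasks per kind, plus overall."""
    by_kind: dict[str, list[bool]] = defaultdict(list)
    for kind, completed in results:
        by_kind[kind].append(completed)
    scores = {kind: sum(flags) / len(flags) for kind, flags in by_kind.items()}
    scores["overall"] = sum(done for _, done in results) / len(results)
    return scores


# One (kind, completed) pair per case, rebuilt from the table's percentages.
haiku = (
    [("typical", True)] * 27 + [("typical", False)] * 3
    + [("multi-project", True)] * 10
    + [("missing risk", True)] * 5 + [("missing risk", False)] * 5
)

scores = score_by_kind(haiku)
print(f"{scores['overall']:.0%}")  # 84%
print(scores["overall"] >= 0.9)    # False
```

The breakdown shows where the misses fall: 5 of Haiku 4.5's 8 wrong answers came from reports with no risk section.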
Work out what one call costs
Now that two models have cleared the floor, cost comes in. You're billed by the token, the small piece of text that models process as a unit, and every response from the Messages API includes a `usage` block that holds the exact token counts you're billed for. The example below is an illustration: a Sonnet 5 call about the size of one of Meridian's, with 780 input tokens and 41 output tokens.

    "usage": {
      "input_tokens": 780,
      "output_tokens": 41
    }

Read those counts from `usage` for each model rather than estimating them from your text. A model's tokenizer is the part that splits text into tokens, and not every model uses the same one, so the same text can come to a different number of tokens on different models. Sonnet 5 and Opus 5 use a newer tokenizer that produces approximately 30% more tokens for the same text than the previous one, which Haiku 4.5 uses.
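Reading the counts takes only a few lines, as in this sketch. The helper name is hypothetical, the response body is trimmed to the two fields in the example, and the sketch assumes those two counts are the only ones your calls are billed for.

```python
import json


def billed_tokens(response_body: str) -> tuple[int, int]:
    """Hypothetical helper: return (input_tokens, output_tokens) for one response."""
    # Assumption: only these two counts are billed for this call.
    usage = json.loads(response_body)["usage"]
    return usage["input_tokens"], usage["output_tokens"]


# A trimmed response body; a real one carries other fields as well.
body = '{"usage": {"input_tokens": 780, "output_tokens": 41}}'
print(billed_tokens(body))  # (780, 41)
```

Save these counts for every call on every model, so each model's cost reflects its own tokenizer.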
Input tokens and output tokens have separate rates, each given per million tokens. The table shows the three models' rates as listed in August 2026, which is when Meridian ran the eval, and Claude's pricing page has the rates that apply today.
| Model | Input (per million tokens) | Output (per million tokens) |
|---|---|---|
| Haiku 4.5 | $1 | $5 |
| Sonnet 5 | $2 | $10 |
| Opus 5 | $5 | $25 |
Each model's rate per million input and output tokens, as listed in August 2026
A call's cost is its input tokens times the input rate, plus its output tokens times the output rate. The example is a Sonnet 5 call, so it uses Sonnet 5's rates from that table.
780 input tokens × $2 per million = $0.0016
41 output tokens × $10 per million = $0.0004
total = $0.0020Compare models by what each completed task costs
Add up what every call in a run costs to get the run cost. Divide the run cost by the number of tasks the model completed, and you get the cost per completed task, which is the figure you compare models on.
You divide by completed tasks, not by calls, because every call is billed, even one that gets the task wrong. A model's wrong answers therefore raise the cost of each task it does complete.
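This sketch chains the two calculations, from the cost of one call to the cost per completed task. The rates and token counts are from the Sonnet 5 example, while the function names and the two-call run are made up to show the effect of a wrong answer.

```python
def call_cost(input_tokens: int, output_tokens: int,
              input_rate: float, output_rate: float) -> float:
    """Cost of one call in dollars, with rates given per million tokens."""
    return (input_tokens * input_rate + output_tokens * output_rate) / 1_000_000


def cost_per_completed_task(calls: list[tuple[int, int, bool]],
                            input_rate: float, output_rate: float) -> float:
    """Hypothetical helper; each call is (input_tokens, output_tokens, completed)."""
    # Every call counts toward the run cost, right or wrong.
    run_cost = sum(call_cost(i, o, input_rate, output_rate) for i, o, _ in calls)
    completed = sum(done for _, _, done in calls)
    # Assumption: a run that completes nothing is treated as infinitely costly.
    return run_cost / completed if completed else float("inf")


print(f"${call_cost(780, 41, 2, 10):.5f}")  # $0.00197

# Made-up run: two calls of the same size, and only one gets the task right.
calls = [(780, 41, True), (780, 41, False)]
print(f"${cost_per_completed_task(calls, 2, 10):.5f}")  # $0.00394
```

In that made-up run, the one completed task carries the cost of both calls, so its price doubles.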
| Model | Completed | Run cost | Cost per completed task |
|---|---|---|---|
| Haiku 4.5 | 42 of 50 | $0.0380 | $0.0009 |
| Sonnet 5 | 50 of 50 | $0.0984 | $0.0020 |
| Opus 5 | 50 of 50 | $0.2323 | $0.0046 |
Run cost and cost per completed task for the 50 cases, at the rates listed in August 2026
Pick the model with the accuracy you need at the lowest cost
Your floor settles which models are candidates, and of those you pick the one whose cost per completed task is lowest. Sonnet 5 and Opus 5 both got 50 of 50, at $0.0020 and $0.0046 per completed task, so on this task Meridian picks Sonnet 5. Haiku 4.5's $0.0009 is the lowest figure in the table, but it isn't a candidate, because it doesn't clear the floor.
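That rule, filter by the floor and then take the cheapest, can be sketched with the figures from Meridian's table. The function name, the data layout, and the 80% floor used for contrast are assumptions.

```python
from typing import Optional

# model: (completed tasks, total cases, run cost in dollars), from the table
results = {
    "Haiku 4.5": (42, 50, 0.0380),
    "Sonnet 5": (50, 50, 0.0984),
    "Opus 5": (50, 50, 0.2323),
}


def pick_model(results: dict[str, tuple[int, int, float]],
               floor: float) -> Optional[str]:
    """Hypothetical helper: cheapest model per completed task that clears the floor."""
    candidates = {
        name: run_cost / completed
        for name, (completed, total, run_cost) in results.items()
        if completed > 0 and completed / total >= floor
    }
    # None means that no model cleared the floor.
    return min(candidates, key=candidates.get, default=None)


print(pick_model(results, 0.9))  # Sonnet 5

# Hypothetical lower floor, to show that the floor drives the choice.
print(pick_model(results, 0.8))  # Haiku 4.5
```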
On a harder task, the most capable model might be the only one that clears the floor, and then it's the right choice. Each result is also tied to the prompt and the cases the eval used. Change the prompt or the cases, and the right model can change too, so run the eval again whenever you change either one.
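One way to notice that a result has gone stale is to store a hash of the prompt and the cases next to it. This is a sketch of that idea rather than part of Meridian's eval, and the function name, prompts, and case are made up.

```python
import hashlib
import json


def eval_fingerprint(prompt: str, cases: list[dict]) -> str:
    """Hypothetical helper: a hash that changes when the prompt or cases change."""
    # sort_keys keeps the hash stable if only the order of dict keys differs.
    payload = json.dumps({"prompt": prompt, "cases": cases}, sort_keys=True)
    return hashlib.sha256(payload.encode("utf-8")).hexdigest()


# Made-up prompt and case for illustration.
cases = [{"input": "Status: delayed", "expected": "delayed"}]
saved = eval_fingerprint("Extract the status.", cases)
current = eval_fingerprint("Extract the schedule status.", cases)

print(saved != current)  # True, so the eval needs another run
```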
This eval doesn't measure latency. If your users wait for the answers, time the responses on your own cases, just as you scored them here.
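A minimal timing sketch follows. The names are hypothetical, the sleep stands in for a real model call, and it assumes your users wait for the whole response, so it times each call from start to finish.

```python
import statistics
import time
from typing import Callable


def time_calls(inputs: list[str], call_model: Callable[[str], object]) -> dict[str, float]:
    """Hypothetical helper: median and slowest response time in seconds."""
    durations = []
    for text in inputs:
        start = time.perf_counter()
        call_model(text)  # assumption: returns only when the full response has arrived
        durations.append(time.perf_counter() - start)
    return {"median": statistics.median(durations), "slowest": max(durations)}


# Stand-in for a real model call.
timings = time_calls(["report one", "report two"], lambda text: time.sleep(0.01))
print(timings)
```

The median shows the typical wait, and the slowest time shows the worst wait among your cases.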
Lower the cost of running the eval
Those five steps give you a model. You can also lower what the eval itself costs. Nobody waits on an eval's answers, so you can send it through the Batch API, which processes requests asynchronously. The Batch API runs the same models at half the price on input and output tokens.
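This sketch builds the list of requests for one model's run without sending it. It assumes each batch request pairs a `custom_id` with the usual Messages API `params`, so check that shape against the Batch API docs. The helper name, model ID, prompt, reports, ID format, and `max_tokens` value are placeholders.

```python
def build_batch_requests(model: str, prompt: str, reports: list[str]) -> list[dict]:
    """Hypothetical helper: one batch request per case."""
    return [
        {
            # A unique ID lets you match each result back to its case.
            "custom_id": f"report-{index:03d}",
            "params": {
                "model": model,
                "max_tokens": 256,  # assumed limit for three short fields
                "system": prompt,
                "messages": [{"role": "user", "content": report}],
            },
        }
        for index, report in enumerate(reports, start=1)
    ]


# Placeholder model ID, prompt, and reports.
batch_requests = build_batch_requests(
    "MODEL_ID",
    "Extract the project ID, schedule status, and top risk.",
    ["# Report one", "# Report two"],
)
print([request["custom_id"] for request in batch_requests])  # ['report-001', 'report-002']
```

Match results to cases by `custom_id` rather than by position, since asynchronous results may come back in a different order.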
When you compare models, don't mix batch rates and standard rates in one comparison. Work out every model's cost at batch rates, or every model's cost at standard rates.
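A quick sketch shows what mixing does to a comparison, using the Sonnet 5 and Opus 5 run costs from the table. It assumes a batch run would use the same token counts as the standard run, so each cost simply halves.

```python
BATCH_FACTOR = 0.5  # batch rates are half the standard rates

# Cost per completed task at standard rates: run cost / completed tasks.
standard = {"Sonnet 5": 0.0984 / 50, "Opus 5": 0.2323 / 50}
# Assumption: same token counts in a batch run, so only the rate changes.
batch = {name: cost * BATCH_FACTOR for name, cost in standard.items()}

# How many times more Opus 5 costs than Sonnet 5.
both_standard = standard["Opus 5"] / standard["Sonnet 5"]
both_batch = batch["Opus 5"] / batch["Sonnet 5"]
mixed = batch["Opus 5"] / standard["Sonnet 5"]

print(f"{both_standard:.2f} {both_batch:.2f} {mixed:.2f}")  # 2.36 2.36 1.18
```

Either consistent basis gives the same ratio, while the mixed one halves it and makes Opus 5 look much closer in cost than it is.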
The bottom line
- Set your accuracy floor first, from what a wrong answer would cost you.
- Give every model the same cases, and drop any model that doesn't clear the floor.
- Take each call's cost from its `usage` block, then divide the run cost by the number of tasks the model completed.
- Of the candidates that clear the floor, pick the one whose cost per completed task is lowest.